# Changelog

## [1.2.2](https://github.com/anthropics/anthropic-sdk-typescript/compare/google-cloud-sdk-v1.2.1...google-cloud-sdk-v1.2.2) (2026-12-16)

### Chores

* **internal:** generate the clients for other platforms
* **internal:** remove unused dev dependencies

## [1.2.1](https://github.com/anthropics/anthropic-sdk-typescript/compare/google-cloud-sdk-v1.2.0...google-cloud-sdk-v1.2.1) (2026-12-14)

### Chores

* **internal:** tidy tests and tool configs

## [1.2.0](https://github.com/anthropics/anthropic-sdk-typescript/compare/google-cloud-sdk-v1.1.5...google-cloud-sdk-v1.2.0) (2026-12-09)

### Features

* support importing `package.json` from each package


### Bug Fixes

* **google-cloud:** send compliance routes to the organization endpoint

## [1.1.5](https://github.com/anthropics/anthropic-sdk-typescript/compare/google-cloud-sdk-v1.1.4...google-cloud-sdk-v1.1.5) (2026-12-07)

### Bug Fixes

* **client:** raise `APIConnectionError` when a Google token request loses its connection

  Previously, a dropped connection during a request to Google for an access token raised google-auth-library's `GaxiosError`.
  It now raises `APIConnectionError`, with the original `GaxiosError` as its `cause`.
  A token request that Google refuses still raises `GaxiosError`.
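
A minimal sketch of how calling code might tell the two failures apart after this change. The two classes are simplified stand-ins for the real error types (their constructors here are assumptions), and `classifyTokenError` is a hypothetical helper, not part of the SDK.

```typescript
// Assumption: simplified stand-in for the real `GaxiosError`.
class GaxiosError extends Error {}

// Assumption: simplified stand-in for the SDK's `APIConnectionError`.
class APIConnectionError extends Error {
  cause: unknown;

  constructor(message: string, cause: unknown) {
    super(message);
    this.cause = cause; // the original error from the token request
  }
}

type TokenFailure = 'connection-lost' | 'refused' | 'other';

// Hypothetical helper: maps a caught error to the kind of failure.
function classifyTokenError(err: unknown): TokenFailure {
  // A dropped connection now arrives wrapped in `APIConnectionError`.
  if (err instanceof APIConnectionError) return 'connection-lost';
  // A refused token request still arrives as a bare `GaxiosError`.
  if (err instanceof GaxiosError) return 'refused';
  return 'other';
}

const dropped = new APIConnectionError('Connection error.', new GaxiosError('socket closed'));
console.log(classifyTokenError(dropped)); // prints "connection-lost"
```

Code that caught `GaxiosError` to detect dropped connections would need to catch `APIConnectionError` instead and read `cause` for the underlying details.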

## [1.1.4](https://github.com/anthropics/anthropic-sdk-typescript/compare/google-cloud-sdk-v1.1.3...google-cloud-sdk-v1.1.4) (2026-11-10)

### Bug Fixes

* **google-cloud:** throw an `AnthropicError` for a project, location or workspace ID such as `;x`, `.;x` or `..;x`
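
One rule that matches all three rejected values is "the text before the first `;` is empty, `.` or `..`". The sketch below assumes that rule; the SDK's actual check may differ, and `hasUnsafeSemicolonPrefix` is a hypothetical name.

```typescript
// Hypothetical helper. Assumption: an ID is unsafe when the part before
// the first `;` is empty, `.` or `..`.
function hasUnsafeSemicolonPrefix(id: string): boolean {
  const semicolon = id.indexOf(';');
  if (semicolon === -1) return false; // no `;`, so this rule does not apply
  const prefix = id.slice(0, semicolon);
  return prefix === '' || prefix === '.' || prefix === '..';
}

console.log(hasUnsafeSemicolonPrefix('..;x')); // prints true
console.log(hasUnsafeSemicolonPrefix('my-project')); // prints false
```

A likely motivation is that some servers treat `;` as the start of path parameters and would read `..;x` as a plain `..` segment.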

## [1.1.3](https://github.com/anthropics/anthropic-sdk-typescript/compare/google-cloud-sdk-v1.1.2...google-cloud-sdk-v1.1.3) (2026-11-04)

### Bug Fixes

* **google-cloud:** percent-encode the project, location and workspace ID in the derived base URL, and throw an `AnthropicError` for a value of `.` or `..`
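
A rough sketch of why both steps are needed, using the standard `encodeURIComponent` as the encoder. The host, the path layout, the helper names and the `AnthropicError` class are illustrative assumptions, not the SDK's real base URL or code.

```typescript
// Assumption: simplified stand-in for the SDK's `AnthropicError`.
class AnthropicError extends Error {}

// Hypothetical helper: makes one value safe to use as a single path segment.
function encodeSegment(name: string, value: string): string {
  // `encodeURIComponent` leaves dots as-is, so dot segments are rejected up front.
  if (value === '.' || value === '..') {
    throw new AnthropicError(`${name} must not be "${value}"`);
  }
  // Characters such as `/`, `?` and `#` are percent-encoded.
  return encodeURIComponent(value);
}

// Hypothetical helper. Assumption: the host and path layout are placeholders.
function deriveBaseURL(project: string, location: string, workspace: string): string {
  const p = encodeSegment('project', project);
  const l = encodeSegment('location', location);
  const w = encodeSegment('workspace', workspace);
  return `https://example.invalid/projects/${p}/locations/${l}/workspaces/${w}`;
}

console.log(deriveBaseURL('a/b', 'us', 'w1'));
// prints "https://example.invalid/projects/a%2Fb/locations/us/workspaces/w1"
```

Encoding the dots instead would not be enough, because the WHATWG URL parser also treats `%2e` and `%2e%2e` as dot segments.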

## [1.1.2](https://github.com/anthropics/anthropic-sdk-typescript/compare/google-cloud-sdk-v1.1.1...google-cloud-sdk-v1.1.2) (2026-10-26)

### Chores

* **internal:** type-check the published declarations of every subpackage


### Documentation

* **examples:** use current model IDs

## [1.1.1](https://github.com/anthropics/anthropic-sdk-typescript/compare/google-cloud-sdk-v1.1.0...google-cloud-sdk-v1.1.1) (2026-10-23)

### Bug Fixes

* **google-cloud:** send user profile routes to the organization endpoint


### Chores

* **internal:** stop expecting the `beta` query param in tests


### Documentation

* **google-cloud:** update the product name in the package description
* **google-cloud:** update the product name

## [1.1.0](https://github.com/anthropics/anthropic-sdk-typescript/compare/google-cloud-sdk-v1.0.0...google-cloud-sdk-v1.1.0) (2026-10-22)

### Features

* **api:** add support for message threads

## [1.0.0](https://github.com/anthropics/anthropic-sdk-typescript/compare/google-cloud-sdk-v0.2.0...google-cloud-sdk-v1.0.0) (2026-10-21)

### ⚠ BREAKING CHANGES

* **api:** add support for new API version 2026-10-21

### Features

* **api:** add support for new API version 2026-10-21

## [0.2.0](https://github.com/anthropics/anthropic-sdk-typescript/compare/google-cloud-sdk-v0.1.0...google-cloud-sdk-v0.2.0) (2026-10-20)

### Features

* **google-cloud:** use the v1 endpoints and add the organization endpoint

## [0.1.0](https://github.com/anthropics/anthropic-sdk-typescript/compare/google-cloud-sdk-v0.0.19...google-cloud-sdk-v0.1.0) (2026-10-14)

### Features

* **api:** add `execution_identity` to Managed Agents agents
* **client:** add native support for OpenTelemetry tracing

  If your app registers a global tracer provider, the SDK will use it to create spans once you upgrade, and those spans will be exported with the rest of your traces. Requests will also carry trace context headers from the global propagator. To disable this, pass `openTelemetry: false` to the client or set `ANTHROPIC_OPEN_TELEMETRY=false`. Learn more in the [documentation](https://platform.claude.com/docs/en/manage-claude/opentelemetry/sdk).
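
The two ways to opt out of tracing can be sketched as follows. Only the `openTelemetry` option and the `ANTHROPIC_OPEN_TELEMETRY` variable come from the release notes; `isTracingEnabled` is a hypothetical helper.

```typescript
// Only the opt-out value from the release notes is modelled here.
interface TracingOptions {
  openTelemetry?: false;
}

// Hypothetical helper. In Node.js, `process.env` could be passed as `env`.
function isTracingEnabled(options: TracingOptions, env: Record<string, string | undefined>): boolean {
  // Opt out through the client option.
  if (options.openTelemetry === false) return false;
  // Opt out through the environment.
  if (env['ANTHROPIC_OPEN_TELEMETRY'] === 'false') return false;
  // On by default.
  return true;
}

console.log(isTracingEnabled({}, {})); // prints true
console.log(isTracingEnabled({ openTelemetry: false }, {})); // prints false
```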


### Chores

* include the license files in the published packages
* **internal:** strip `@internal` declarations from published types

## [0.0.19](https://github.com/anthropics/anthropic-sdk-typescript/compare/google-cloud-sdk-v0.0.18...google-cloud-sdk-v0.0.19) (2026-10-08)

### Chores

* **ci:** check that pull requests update the changelog

## 0.0.18 (2026-10-07)

Full Changelog: [google-cloud-sdk-v0.0.17...google-cloud-sdk-v0.0.18](https://github.com/anthropics/anthropic-sdk-typescript/compare/google-cloud-sdk-v0.0.17...google-cloud-sdk-v0.0.18)

## 0.0.17 (2026-09-30)

Full Changelog: [google-cloud-sdk-v0.0.16...google-cloud-sdk-v0.0.17](https://github.com/anthropics/anthropic-sdk-typescript/compare/google-cloud-sdk-v0.0.16...google-cloud-sdk-v0.0.17)

## 0.0.16 (2026-09-30)

Full Changelog: [google-cloud-sdk-v0.0.15...google-cloud-sdk-v0.0.16](https://github.com/anthropics/anthropic-sdk-typescript/compare/google-cloud-sdk-v0.0.15...google-cloud-sdk-v0.0.16)

## 0.0.15 (2026-09-28)

Full Changelog: [google-cloud-sdk-v0.0.14...google-cloud-sdk-v0.0.15](https://github.com/anthropics/anthropic-sdk-typescript/compare/google-cloud-sdk-v0.0.14...google-cloud-sdk-v0.0.15)

## 0.0.14 (2026-09-22)

Full Changelog: [google-cloud-sdk-v0.0.13...google-cloud-sdk-v0.0.14](https://github.com/anthropics/anthropic-sdk-typescript/compare/google-cloud-sdk-v0.0.13...google-cloud-sdk-v0.0.14)

## 0.0.13 (2026-09-18)

Full Changelog: [google-cloud-sdk-v0.0.12...google-cloud-sdk-v0.0.13](https://github.com/anthropics/anthropic-sdk-typescript/compare/google-cloud-sdk-v0.0.12...google-cloud-sdk-v0.0.13)

### Chores

* **internal:** build the sub-packages with TypeScript 6.0.3 ([8a69ff5](https://github.com/anthropics/anthropic-sdk-typescript/commit/8a69ff594ffeec3f6bd964030086b01ae5354aaf))
* **internal:** switch unit tests from jest to vitest ([788c9c6](https://github.com/anthropics/anthropic-sdk-typescript/commit/788c9c62ba2bd8180ffc7dcebd1cee14cd692d03))

## 0.0.12 (2026-09-15)

Full Changelog: [google-cloud-sdk-v0.0.11...google-cloud-sdk-v0.0.12](https://github.com/anthropics/anthropic-sdk-typescript/compare/google-cloud-sdk-v0.0.11...google-cloud-sdk-v0.0.12)

### Chores

* **internal:** move the sub-packages off ts-node and modernise their tsconfig ([1d7cd91](https://github.com/anthropics/anthropic-sdk-typescript/commit/1d7cd915ab581332085f738d1eb5ed17464004d7))

## 0.0.11 (2026-08-26)

Full Changelog: [google-cloud-sdk-v0.0.10...google-cloud-sdk-v0.0.11](https://github.com/anthropics/anthropic-sdk-typescript/compare/google-cloud-sdk-v0.0.10...google-cloud-sdk-v0.0.11)

### Chores

* **examples:** remove redundant `main().catch` boilerplate ([154ace7](https://github.com/anthropics/anthropic-sdk-typescript/commit/154ace7ea8ccd66d59b3a7d2ca61dcff82b39417))

## 0.0.10 (2026-08-19)

Full Changelog: [google-cloud-sdk-v0.0.9...google-cloud-sdk-v0.0.10](https://github.com/anthropics/anthropic-sdk-typescript/compare/google-cloud-sdk-v0.0.9...google-cloud-sdk-v0.0.10)

### Chores

* **internal:** use a single pnpm workspace lockfile ([#359](https://github.com/anthropics/anthropic-sdk-typescript/issues/359)) ([3c32145](https://github.com/anthropics/anthropic-sdk-typescript/commit/3c32145d2bc4d53888c6c6857c9af216eec95fb9))

## 0.0.9 (2026-08-13)

Full Changelog: [google-cloud-sdk-v0.0.8...google-cloud-sdk-v0.0.9](https://github.com/anthropics/anthropic-sdk-typescript/compare/google-cloud-sdk-v0.0.8...google-cloud-sdk-v0.0.9)

### Chores

* **internal:** empty commit to trigger builds ([#1148](https://github.com/anthropics/anthropic-sdk-typescript/issues/1148)) ([c5c1d5c](https://github.com/anthropics/anthropic-sdk-typescript/commit/c5c1d5c0f84c564dd25ea2a65488ad8b282cb603))
* **internal:** empty commit to trigger builds ([#1148](https://github.com/anthropics/anthropic-sdk-typescript/issues/1148)) ([366ca73](https://github.com/anthropics/anthropic-sdk-typescript/commit/366ca73374e8577b5c8c453ce2344a388e021a68))

## 0.0.8 (2026-08-13)

Full Changelog: [google-cloud-sdk-v0.0.7...google-cloud-sdk-v0.0.8](https://github.com/anthropics/anthropic-sdk-typescript/compare/google-cloud-sdk-v0.0.7...google-cloud-sdk-v0.0.8)

### Chores

* **internal:** empty commit to trigger builds ([#1148](https://github.com/anthropics/anthropic-sdk-typescript/issues/1148)) ([940dab8](https://github.com/anthropics/anthropic-sdk-typescript/commit/940dab810542b38bf73aeae84d6e9ceaf2a44730))

## 0.0.7 (2026-08-07)

Full Changelog: [google-cloud-sdk-v0.0.6...google-cloud-sdk-v0.0.7](https://github.com/anthropics/anthropic-sdk-typescript/compare/google-cloud-sdk-v0.0.6...google-cloud-sdk-v0.0.7)

### Bug Fixes

* **client:** use hardcoded `User-Agent` strings instead of constructor names ([0b97f04](https://github.com/anthropics/anthropic-sdk-typescript/commit/0b97f04042584d234162a7ff8a5c4b8095ad800e))


### Chores

* **internal/deps:** install tsc-multi from the npm registry ([#265](https://github.com/anthropics/anthropic-sdk-typescript/issues/265)) ([c787f90](https://github.com/anthropics/anthropic-sdk-typescript/commit/c787f9022cf7ba0703bf7399dcb63e491615d2e8))
* **internal/deps:** refresh provider package dev tooling to mirror-available versions ([#268](https://github.com/anthropics/anthropic-sdk-typescript/issues/268)) ([c368b2e](https://github.com/anthropics/anthropic-sdk-typescript/commit/c368b2e6b5e9b406d40e7b69b099ec6679081685))

## 0.0.6 (2026-07-17)

Full Changelog: [google-cloud-sdk-v0.0.5...google-cloud-sdk-v0.0.6](https://github.com/anthropics/anthropic-sdk-typescript/compare/google-cloud-sdk-v0.0.5...google-cloud-sdk-v0.0.6)

### Bug Fixes

* **google-cloud:** bump google-auth-library to ^10.2.0 ([#230](https://github.com/anthropics/anthropic-sdk-typescript/issues/230)) ([01e74ee](https://github.com/anthropics/anthropic-sdk-typescript/commit/01e74ee298c6f25376ba2b4ed986cd28fb6752cb))


### Chores

* **internal:** tidy changelog ([4d3022d](https://github.com/anthropics/anthropic-sdk-typescript/commit/4d3022d92c27dd35ecfb38e85fc5146f0280f0d4))
* **internal:** version bump ([eb97e85](https://github.com/anthropics/anthropic-sdk-typescript/commit/eb97e8577279fb150582297d2a0924a297185c3c))

## 0.0.5 (2026-07-17)

Full Changelog: [google-cloud-sdk-v0.0.4...google-cloud-sdk-v0.0.5](https://github.com/anthropics/anthropic-sdk-typescript/compare/google-cloud-sdk-v0.0.4...google-cloud-sdk-v0.0.5)

### Chores

* **internal:** version bump

## 0.0.4 (2026-07-16)

Full Changelog: [google-cloud-sdk-v0.0.3...google-cloud-sdk-v0.0.4](https://github.com/anthropics/anthropic-sdk-typescript/compare/google-cloud-sdk-v0.0.3...google-cloud-sdk-v0.0.4)

### Chores

* **internal:** version bump ([eb97e85](https://github.com/anthropics/anthropic-sdk-typescript/commit/eb97e8577279fb150582297d2a0924a297185c3c))

## 0.0.3 (2026-07-16)

Full Changelog: [google-cloud-sdk-v0.0.2...google-cloud-sdk-v0.0.3](https://github.com/anthropics/anthropic-sdk-typescript/compare/google-cloud-sdk-v0.0.2...google-cloud-sdk-v0.0.3)

## 0.0.2 (2026-07-16)

Full Changelog: [google-cloud-sdk-v0.0.1...google-cloud-sdk-v0.0.2](https://github.com/anthropics/anthropic-sdk-typescript/compare/google-cloud-sdk-v0.0.1...google-cloud-sdk-v0.0.2)

### Chores

* **internal:** version bump ([eb97e85](https://github.com/anthropics/anthropic-sdk-typescript/commit/eb97e8577279fb150582297d2a0924a297185c3c))
