# Anthropic SDK for Claude Models on Google Cloud (Anthropic managed)

[![NPM version](https://img.shields.io/npm/v/@anthropic-ai/google-cloud-sdk.svg?color=blue)](https://npmjs.org/package/@anthropic-ai/google-cloud-sdk)

This library provides convenient access to Claude Models on Google Cloud (Anthropic managed), the first-party Claude API served through Google Cloud. It exposes the full Anthropic API surface and authenticates with a Google bearer token.

For the direct Claude API at api.anthropic.com, see [`@anthropic-ai/sdk`](https://github.com/anthropics/anthropic-sdk-typescript). For the `:rawPredict` publisher-model API, see [`@anthropic-ai/vertex-sdk`](https://github.com/anthropics/anthropic-sdk-typescript).

## Installation

```bash
npm install @anthropic-ai/google-cloud-sdk
```

## Usage

```ts
import { AnthropicGoogleCloud } from '@anthropic-ai/google-cloud-sdk';

const client = new AnthropicGoogleCloud({
  project: 'my-gcp-project', // or ANTHROPIC_GOOGLE_CLOUD_PROJECT
  workspaceId: 'wrkspc_...', // or ANTHROPIC_GOOGLE_CLOUD_WORKSPACE_ID
});

const message = await client.messages.create({
  model: 'claude-haiku-5-5',
  max_tokens: 1024,
  messages: [{ role: 'user', content: 'Hello, Claude!' }],
});

console.log(message.content);
```
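
`message.content` is an array of typed content blocks, not a single string. If you only need the reply text, a small helper can collect it. This is a minimal sketch: `textOf` and `ContentBlockLike` are hypothetical names, not SDK exports, and the type models only the two fields the helper reads.

```ts
// Hypothetical structural type: only the fields this helper reads.
interface ContentBlockLike {
  type: string;
  text?: string;
}

// Hypothetical helper: keeps the text blocks, in order, and skips all other block types.
function textOf(content: ReadonlyArray<ContentBlockLike>): string {
  return content
    .filter((block) => block.type === 'text')
    .map((block) => block.text ?? '')
    .join('');
}
```

With it, `console.log(textOf(message.content))` prints only the text.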

See [`examples/`](examples) for runnable basic and streaming examples.

## Configuration

| Option        | Environment variable                  | Notes                                                                                                                                                                            |
| ------------- | ------------------------------------- | -------------------------------------------------------------------------------------------------------------------------------------------------------------------------------- |
| `project`     | `ANTHROPIC_GOOGLE_CLOUD_PROJECT`      | GCP project ID, used to derive the base URL. When neither is set (and no `baseURL` is given), it is resolved lazily from your Google credentials at or before the first request. |
| `location`    | `ANTHROPIC_GOOGLE_CLOUD_LOCATION`     | GCP location. Optional; defaults to `global`.                                                                                                                                    |
| `workspaceId` | `ANTHROPIC_GOOGLE_CLOUD_WORKSPACE_ID` | Required when the base URL is derived, except for organization-level routes (`/v1/organizations/*`, `/v1/compliance/*`, `/v1/user_profiles`), which need none.                   |
| `baseURL`     | `ANTHROPIC_GOOGLE_CLOUD_BASE_URL`     | Overrides the base URL derived from `project` + `location` + `workspaceId`.                                                                                                      |
| `skipAuth`    | —                                     | Skips the bearer token, for gateways that authenticate upstream.                                                                                                                 |
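
The rules in this table can be modeled in a few lines. This is a sketch of the documented behavior, not the SDK's source: `resolveOptions` and `needsWorkspaceId` are hypothetical helpers. It assumes that an explicit option wins over its environment variable and that sub-paths of `/v1/user_profiles` also count as organization-level.

```ts
interface ClientOptions {
  project?: string | undefined;
  location?: string | undefined;
  workspaceId?: string | undefined;
  baseURL?: string | undefined;
}

// Hypothetical helper. Assumption: an explicit option wins over its environment variable.
function resolveOptions(opts: ClientOptions, env: Record<string, string | undefined>): ClientOptions {
  return {
    // May stay undefined, in which case the client resolves it lazily from credentials.
    project: opts.project ?? env['ANTHROPIC_GOOGLE_CLOUD_PROJECT'],
    location: opts.location ?? env['ANTHROPIC_GOOGLE_CLOUD_LOCATION'] ?? 'global',
    workspaceId: opts.workspaceId ?? env['ANTHROPIC_GOOGLE_CLOUD_WORKSPACE_ID'],
    baseURL: opts.baseURL ?? env['ANTHROPIC_GOOGLE_CLOUD_BASE_URL'],
  };
}

// Hypothetical helper: does a request to `path` (no query string) need a workspace ID?
function needsWorkspaceId(resolved: ClientOptions, path: string): boolean {
  // An explicit base URL is not derived, so no workspace ID is needed.
  if (resolved.baseURL) return false;

  const isOrganizationRoute =
    path.startsWith('/v1/organizations/') ||
    path.startsWith('/v1/compliance/') ||
    path === '/v1/user_profiles' ||
    path.startsWith('/v1/user_profiles/'); // Assumption: sub-paths count too.
  return !isOrganizationRoute;
}
```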

When the project is resolved lazily, await `client.ready` to fail fast on misconfiguration instead of waiting for the first request.
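
One way to apply this is a startup check. This is a minimal sketch, assuming `client.ready` is a promise that rejects on misconfiguration; `assertConfigured` and its error message are hypothetical, not part of the SDK.

```ts
// Assumption: `ready` is a promise that rejects when the client is misconfigured.
interface HasReady {
  ready: Promise<unknown>;
}

// Hypothetical helper: resolves once the client is ready, otherwise throws with context.
async function assertConfigured(client: HasReady): Promise<void> {
  try {
    await client.ready;
  } catch (err) {
    const reason = err instanceof Error ? err.message : String(err);
    throw new Error(`Google Cloud client is misconfigured: ${reason}`);
  }
}
```

Calling `await assertConfigured(client)` before your server starts accepting traffic surfaces the problem at boot rather than on a user's request.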

## Authentication

Authentication uses a Google bearer token, resolved in this order of precedence: an explicit `bearerTokenProvider`, then a [google-auth-library](https://www.npmjs.com/package/google-auth-library) `googleAuth` / `authClient`, then [Application Default Credentials](https://cloud.google.com/docs/authentication/application-default-credentials) (ADC).

This client never uses the base SDK's Anthropic credential sources: `ANTHROPIC_API_KEY`, `ANTHROPIC_AUTH_TOKEN`, and profile config files are all ignored, and the only `Authorization` header it sends is the Google bearer token.
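
The precedence can be sketched as a short decision function. `pickCredentialSource` and its return labels are hypothetical and do not reflect the SDK's internals. `skipAuth` can't be combined with the credential options, and the sketch treats `googleAuth` and `authClient` as one tier.

```ts
interface AuthOptions {
  skipAuth?: boolean;
  bearerTokenProvider?: () => Promise<string>;
  googleAuth?: object;
  authClient?: object;
}

// Hypothetical labels for the credential tiers.
type CredentialSource = 'none' | 'provider' | 'google-auth-library' | 'adc';

// Hypothetical helper. It takes no Anthropic API key, token, or profile as input,
// because those sources are ignored.
function pickCredentialSource(opts: AuthOptions): CredentialSource {
  if (opts.skipAuth) return 'none'; // No bearer token. skipAuth can't be combined with the options below.
  if (opts.bearerTokenProvider) return 'provider';
  if (opts.googleAuth || opts.authClient) return 'google-auth-library';
  return 'adc';
}
```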

### Application Default Credentials

Set up ADC (e.g. `gcloud auth application-default login`), and the client fetches and refreshes a bearer token for you. No auth options are needed.

### Custom Google credentials

Pass a `GoogleAuth` (as `googleAuth`) or an `AuthClient` (as `authClient`) to override the default credential chain, for example to use impersonated credentials:

```ts
import { AnthropicGoogleCloud } from '@anthropic-ai/google-cloud-sdk';
import { GoogleAuth } from 'google-auth-library';

const client = new AnthropicGoogleCloud({
  project: 'my-gcp-project',
  workspaceId: 'wrkspc_...',
  googleAuth: new GoogleAuth({ scopes: 'https://www.googleapis.com/auth/cloud-platform' }),
});
```
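
For impersonation, one option is to build an `Impersonated` client from google-auth-library and pass it as `authClient`. This configuration sketch assumes that `authClient` accepts an `Impersonated` instance; the service account email is a hypothetical placeholder.

```ts
import { AnthropicGoogleCloud } from '@anthropic-ai/google-cloud-sdk';
import { GoogleAuth, Impersonated } from 'google-auth-library';

const scopes = ['https://www.googleapis.com/auth/cloud-platform'];

// The source identity (ADC here) requests short-lived tokens for the target service account.
const sourceClient = await new GoogleAuth({ scopes }).getClient();

const client = new AnthropicGoogleCloud({
  project: 'my-gcp-project',
  workspaceId: 'wrkspc_...',
  // Assumption: `authClient` accepts an `Impersonated` instance.
  authClient: new Impersonated({
    sourceClient,
    targetPrincipal: 'my-sa@my-gcp-project.iam.gserviceaccount.com', // hypothetical placeholder
    targetScopes: scopes,
  }),
});
```

The source identity needs permission to mint tokens for the target account, typically through the Service Account Token Creator role.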

### Bearer token provider

If you already mint Google access tokens yourself, supply a `bearerTokenProvider`. It is invoked on every request and takes precedence over `googleAuth` / `authClient` and ADC:

```ts
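import { AnthropicGoogleCloud } from '@anthropic-ai/google-cloud-sdk';

const client = new AnthropicGoogleCloud({
  project: 'my-gcp-project',
  workspaceId: 'wrkspc_...',
  // `myTokenSource` is a placeholder for your own token-minting code.
  bearerTokenProvider: async () => myTokenSource.getAccessToken(),
});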
```
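
Because the provider runs on every request, you may want to cache tokens if minting one is expensive. This is a minimal sketch, assuming the provider resolves to the token string and your token source reports an expiry time. `cachedTokenProvider`, `MintedToken`, and the 60-second margin are hypothetical, not part of the SDK.

```ts
// Assumption: your token source reports when each token expires (epoch milliseconds).
interface MintedToken {
  token: string;
  expiresAtMs: number;
}

// Hypothetical helper: wraps `mint` so a token is reused until shortly before it expires.
function cachedTokenProvider(
  mint: () => Promise<MintedToken>,
  marginMs = 60_000,
  now: () => number = Date.now,
): () => Promise<string> {
  let cached: MintedToken | undefined;
  let inFlight: Promise<MintedToken> | undefined;

  return async () => {
    if (cached && now() < cached.expiresAtMs - marginMs) return cached.token;

    // Concurrent callers share a single refresh instead of each minting a token.
    if (!inFlight) inFlight = mint();
    const pending = inFlight;
    try {
      const fresh = await pending;
      cached = fresh;
      return fresh.token;
    } finally {
      // Clear on success or failure so a failed refresh is retried by the next call.
      if (inFlight === pending) inFlight = undefined;
    }
  };
}
```

Pass the result as `bearerTokenProvider: cachedTokenProvider(mint)`. The margin reduces the chance that a token expires while a request is in transit.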

### Pre-authenticated proxy

If a gateway or proxy authenticates upstream on your behalf, set `skipAuth` to skip the bearer token (with an explicit `baseURL`, no `workspaceId` is needed):

```ts
import { AnthropicGoogleCloud } from '@anthropic-ai/google-cloud-sdk';

const client = new AnthropicGoogleCloud({
  baseURL: 'https://my-proxy.example.com',
  skipAuth: true,
});
```
